# eli5

Explain any topic like I'm 5.

```
/eli5 how does DNS work
```

Produces an HTML artifact that uses big pictures and very few words to explain the topic to someone who knows nothing about it.
